Applying AI Fluency to learning materials and assignments

Lesson 4 · 25 min

In this lesson

By the end, you’ll be able to:
  • Build teaching materials with an AI assistant by applying the 4D framework
  • Leverage established context for coherent material development
  • Apply systematic quality control through Discernment
  • Build materials that work together as an integrated learning experience

Applying AI Fluency to learning materials and assignments · 10 min

Summary

This video explores using AI Fluency to create the materials students actually work with, from lecture slides to assessments. We demonstrate how the context built in previous lessons makes material creation more coherent and effective. The video shows how to apply all 4Ds to material creation:

  • Delegation involves understanding what materials you need and why, drawing on your problem awareness and platform understanding.
  • Description leverages your established context while adding specific requirements for each material.
  • Discernment, paired with Description in an iterative loop, becomes a powerful refinement tool: rather than simply accepting or rejecting AI suggestions, you explain why they do or don't work for your specific students.
  • Diligence encompasses protecting sensitive data, verifying accuracy, checking for bias, and being transparent about AI's role.

We also address the challenge of maintaining academic integrity when students have access to AI too, emphasizing that fluency helps us design assessments that promote authentic learning. The video concludes by noting that while this approach saves time, the real transformation is in quality: materials that build coherently, align with objectives, and embody your pedagogical vision.

Key takeaways

  • Established context makes each new workflow better than starting fresh
  • The Description-Discernment loop refines materials through meaningful iteration
  • Different materials require different delegation strategies
  • Focus on coherence and quality, not just efficiency

Exercises

Creating Learning Materials

Estimated time: 50 minutes.

Continue your course (re)design conversation from lesson 2, or generate a summary of that conversation to use as input for a new one. You can also share this course's video transcripts with your AI partner (see Lesson resources).

Building on this context, create one or more of these learning materials.

Option 1: Lecture Slide Deck

Setting up the task:

  • Share your course context and reference the specific topic
  • Explain your presentation style and classroom dynamics
  • Discuss what the slides should accomplish vs. what you'll provide verbally
  • Indicate any visual preferences or institutional templates

Creating and refining:

  • Ask for an initial slide outline
  • Evaluate: Is the flow logical? Is the complexity appropriate?
  • For each slide, consider: What would you need to add or modify?
  • Pick one crucial slide to develop in detail together
  • Explain why certain approaches work better for your students
  • Combine the results to build out the full deck

Final check:

  • Verify factual accuracy
  • Note where images or citations are needed
  • Document how AI contributed to the deck

Option 2: Study/Revision Guide

Setting up the task:

  • Reference the lecture topic you just worked on, or the topic the guide should cover
  • Describe how your students typically study
  • Explain what kinds of study aids have worked well (or poorly) in the past
  • Indicate whether this is for independent study or guided review

Creating and refining:

  • Work with AI to identify key concepts students must master
  • Develop self-check questions at varying difficulty levels
  • Ask AI to anticipate common misconceptions
  • Create connections to other course topics
  • Evaluate whether the guide truly helps students learn independently

Final check:

  • Ensure answer keys are accurate
  • Verify alignment with your assessments
  • Check accessibility and clarity
  • Note where citations are needed

Option 3: Interactive In-Class Exercise

Setting up the task:

  • Describe your classroom setup and typical class size
  • Explain how much time you have for the activity
  • Share what kinds of interactions work well with your students
  • Indicate learning goals for this specific exercise

Creating and refining:

  • Collaborate on an activity that reinforces your topic
  • Think through logistics: How will students form groups? Share results?
  • Ask AI to help anticipate different student responses
  • Develop clear instructions and timing
  • Create facilitation notes for yourself
  • Consider: What if the activity goes too fast? Too slow?

Final check:

  • Test instructions for clarity
  • Consider accessibility and different learning styles
  • Plan for contingencies

Option 4: Knowledge Check Quiz

Setting up the task:

  • Reference your learning objectives
  • Explain what level of understanding you're assessing
  • Discuss your approach to academic integrity
  • Indicate whether this is a formative or summative assessment

Creating and refining:

  • Develop 5-10 questions of varying difficulty
  • Mix question types (multiple choice, short answer, application)
  • Connect each question to specific objectives
  • Ask AI to help write clear question stems and plausible distractors
  • Create detailed answer explanations (why the right answers are right and the wrong answers are wrong)

Final check:

  • Verify all answers are correct
  • Check for unintended bias or confusion
  • Ensure an appropriate level of challenge
  • Consider how students might misinterpret questions

Lesson reflection

  • How did having established context affect the quality of materials generated?
  • How did these materials build on and reference each other?

What's next

You've now experienced the full cycle of AI Fluency in teaching, from establishing your pedagogical context to creating coherent learning materials. In the next lesson, you can take a short quiz and earn a completion badge.

Ready to deepen your expertise? If you haven't already, take our comprehensive AI Fluency: Framework & Foundations course for extended practice with the 4Ds across all contexts. When you complete it, you'll earn a completion badge to showcase your AI fluency skills to colleagues and administrators.

Finally, if you're curious about bringing AI Fluency to your students, check out our Teaching AI Fluency course.