You've reached the final quiz for AI Fluency for educators. Its 6 questions revisit the 4D Framework, how it applies to course design and learning objectives, and its role in developing assessments and learning materials with AI. A score of 80% or higher passes. Once you pass, your completion badge is added to your account, where you can view it and share a verifiable link.
Course quiz
Quiz · 5 min